# ruby-lsp

Ruby language server plugin for Claude Code, providing code intelligence and analysis through Shopify's Ruby LSP.

## Supported Extensions
`.rb`, `.rake`, `.gemspec`, `.ru`, `.erb`
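
A minimal sketch of what this list covers. The `supported_file?` helper and the sample paths are hypothetical and not part of the plugin:

```ruby
# Extensions copied from the list above.
SUPPORTED_EXTENSIONS = %w[.rb .rake .gemspec .ru .erb].freeze

# Hypothetical helper.
def supported_file?(path)
  SUPPORTED_EXTENSIONS.include?(File.extname(path))
end

puts supported_file?("app/models/user.rb")       # => true
puts supported_file?("app/views/index.html.erb") # => true
```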

## Installation

### Via gem (recommended)
```bash
gem install ruby-lsp
```
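
To confirm the install worked, you can check that the gem is visible to the current Ruby and that its executable is on your `PATH`. This is a rough sketch that assumes a Unix-like system and that the server is launched by the name `ruby-lsp`; both helper names are hypothetical:

```ruby
# Hypothetical helper: true if RubyGems knows any version of the gem.
def gem_installed?(name)
  Gem::Specification.find_all_by_name(name).any?
end

# Hypothetical helper: first executable file named `name` on PATH, or nil.
# Assumption: Unix-like system (Windows suffixes such as .bat are not tried).
def find_executable(name)
  ENV.fetch("PATH", "")
     .split(File::PATH_SEPARATOR)
     .map { |dir| File.join(dir, name) }
     .find { |path| File.file?(path) && File.executable?(path) }
end

puts "gem installed: #{gem_installed?('ruby-lsp')}"
puts "executable:    #{find_executable('ruby-lsp') || 'not found on PATH'}"
```

If the gem is installed but the executable is not found, the gem executable directory (listed by `gem environment`) is probably missing from `PATH`.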

### Via Bundler
Add the gem to your `Gemfile`:
```ruby
gem 'ruby-lsp', group: :development
```

Then run:
```bash
bundle install
```
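
One way to see which version Bundler resolved is to read it from `Gemfile.lock`. This sketch assumes the usual lockfile layout, where resolved gems are indented four spaces under `specs:`; the `locked_version` helper is hypothetical:

```ruby
# Hypothetical helper: returns the locked version string, or nil if absent.
# Assumption: resolved gems appear as "    name (version)" under specs:.
def locked_version(lockfile, name)
  lockfile[/^ {4}#{Regexp.escape(name)} \(([^)]+)\)$/, 1]
end

if File.exist?("Gemfile.lock")
  version = locked_version(File.read("Gemfile.lock"), "ruby-lsp")
  puts version ? "ruby-lsp #{version} is locked" : "ruby-lsp is not in the bundle"
else
  puts "No Gemfile.lock here; run this from the project root"
end
```

Requiring exactly four leading spaces skips the dependency constraints nested under other gems, which are indented further.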

## Requirements
- Ruby 3.0 or later
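
A small sketch for checking the active interpreter against this minimum; the `supported_ruby?` helper is hypothetical:

```ruby
# Minimum version from the requirement above.
MINIMUM_RUBY = Gem::Version.new("3.0")

# Hypothetical helper: defaults to the version of the running interpreter.
def supported_ruby?(version = RUBY_VERSION)
  Gem::Version.new(version) >= MINIMUM_RUBY
end

puts supported_ruby?("2.7.8") # => false
puts supported_ruby?("3.0.0") # => true
puts "Running Ruby #{RUBY_VERSION}, supported: #{supported_ruby?}"
```

`Gem::Version` compares version segments numerically, so a version like `10.0` sorts after `3.0`, which a plain string comparison would get wrong.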

## More Information
- [Ruby LSP Website](https://shopify.github.io/ruby-lsp/)
- [GitHub Repository](https://github.com/Shopify/ruby-lsp)
